Chapter 04

Agentic use cases for financial services

With the right agentic foundations in place, financial services organizations can apply autonomous AI agents to a variety of high-impact use cases, including fraud detection and prevention, customer service automation, portfolio optimization and advisory, and code modernization.

Fraud detection and prevention

Your fraud team faces an impossible task: analyzing millions of transactions in real time while fraudsters constantly evolve their tactics. AI agents change the equation.

Real-time transaction monitoring leverages Claude in Bedrock to process millions of transactions per second with sub-100ms response times. The architecture combines Bedrock's streaming inference with Amazon Kinesis Data Streams (opens in new tab) to analyze transaction patterns, merchant profiles, and customer behavior instantly. AWS Lambda (opens in new tab) triggers Claude's analysis on high-risk transactions while Amazon DynamoDB (opens in new tab) maintains real-time fraud scores, enabling instant decisions that balance security with customer experience.
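
One way to picture this tiered flow is a minimal sketch of a Lambda handler that scores every Kinesis record with cheap rules and calls Claude only for the high-risk ones. The transaction fields, rule weights, and threshold are illustrative assumptions; `ask_claude` is a hypothetical stand-in for a Bedrock call, and a plain dictionary stands in for the DynamoDB table.

```python
import base64
import json

REVIEW_THRESHOLD = 0.6  # Assumed cutoff for a "high-risk" transaction.


def rule_score(txn):
    """Fast first-pass risk score between 0 and 1 (hypothetical rules)."""
    score = 0.0
    if txn["amount"] > 5000:
        score += 0.4
    if txn["country"] != txn["home_country"]:
        score += 0.3
    if txn["new_device"]:
        score += 0.3
    return round(score, 2)


def make_handler(score_store, ask_claude):
    """Build a handler; score_store and ask_claude are hypothetical stand-ins."""

    def handler(event, context=None):
        escalated = []
        for record in event["Records"]:
            # Kinesis delivers each payload to Lambda as base64-encoded data.
            txn = json.loads(base64.b64decode(record["kinesis"]["data"]))
            entry = {"score": rule_score(txn)}
            # Only transactions at or above the threshold incur a model call.
            if entry["score"] >= REVIEW_THRESHOLD:
                entry["analysis"] = ask_claude(txn)
                escalated.append(txn["id"])
            score_store[txn["id"]] = entry
        return {"escalated": escalated}

    return handler
```

Filtering first keeps the slower model call off the path that most transactions take.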

Pattern recognition and anomaly detection extend beyond traditional rule-based systems through Claude's multidimensional analysis capabilities. Using Bedrock's batch inference, Claude analyzes historical data in Amazon Simple Storage Service (Amazon S3) to identify emerging fraud patterns, then feeds those insights to real-time monitoring agents. The system also incorporates unstructured data, such as customer communications, social media signals, and dark web intelligence, to create an adaptive fraud detection network.
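
As a rough sketch of the batch side, a team might shortlist unusual historical transactions and package them as JSONL input for a Bedrock batch inference job. The shortlisting step here uses a modified z-score based on the median absolute deviation, which is an assumed technique chosen for illustration; the field names, cutoff, and prompt are also assumptions.

```python
import json
from statistics import median


def robust_outliers(txns, cutoff=3.5):
    """Return transactions whose modified z-score exceeds an assumed cutoff."""
    amounts = [t["amount"] for t in txns]
    center = median(amounts)
    mad = median(abs(a - center) for a in amounts)
    if mad == 0:
        return []  # The score is undefined when the typical spread is zero.
    # 0.6745 rescales the MAD so scores are comparable to standard z-scores.
    return [t for t in txns if 0.6745 * abs(t["amount"] - center) / mad > cutoff]


def to_batch_jsonl(txns, notes_by_id):
    """Pair each transaction with its unstructured notes, one record per line."""
    lines = []
    for txn in txns:
        # Hypothetical prompt combining structured and unstructured evidence.
        prompt = (
            "Describe any fraud pattern suggested by this transaction.\n"
            f"Transaction: {json.dumps(txn)}\n"
            f"Related notes: {notes_by_id.get(txn['id'], 'none')}"
        )
        lines.append(json.dumps({
            "recordId": txn["id"],
            "modelInput": {
                "anthropic_version": "bedrock-2023-05-31",
                "max_tokens": 512,
                "messages": [{"role": "user", "content": prompt}],
            },
        }))
    return "\n".join(lines)
```

The resulting file would be uploaded to Amazon S3 as the job's input. The median and MAD are used instead of the mean and standard deviation because a few extreme amounts barely move them.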

Customer service automation

Your service team knows every customer interaction shapes loyalty. AI agents help deliver the instant, personalized service customers expect.

Intelligent routing and resolution shorten support times by identifying customer intent at first contact. Specialized Claude agents handle different service areas, including account inquiries, disputes, and loan applications, while Amazon Connect immediately routes each customer to the right agent. The system analyzes previous interactions, account status, and real-time sentiment to assemble comprehensive context before the conversation begins.
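
A minimal sketch of that routing step is a Lambda function invoked from an Amazon Connect flow, returning string values the flow can branch on. The agent names, the `customer_id` attribute, the `utterance` parameter, and the confidence threshold are assumptions; `classify_intent` (a Claude call) and `load_context` (a customer data lookup) are hypothetical helpers.

```python
# Hypothetical mapping from detected intent to a specialized agent.
AGENTS = {
    "account_inquiry": "AccountAgent",
    "dispute": "DisputeAgent",
    "loan_application": "LoanAgent",
}
FALLBACK = "GeneralQueue"  # Assumed destination for unclear requests.
MIN_CONFIDENCE = 0.7  # Assumed threshold for trusting the classification.


def make_router(classify_intent, load_context):
    """Build a handler from two hypothetical helpers."""

    def handler(event, context=None):
        details = event["Details"]
        customer_id = details["ContactData"]["Attributes"]["customer_id"]
        utterance = details["Parameters"]["utterance"]

        # Gather account context before classifying the request.
        customer = load_context(customer_id)
        intent, confidence = classify_intent(utterance, customer)

        # Unknown or low-confidence intents go to the fallback queue.
        if confidence >= MIN_CONFIDENCE:
            target = AGENTS.get(intent, FALLBACK)
        else:
            target = FALLBACK

        # A flat map of strings lets the contact flow branch on each value.
        return {
            "target": target,
            "intent": intent,
            "account_status": customer["account_status"],
        }

    return handler
```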

Omnichannel support maintains a consistent experience across all touchpoints. Through Bedrock's unified API, a single Claude agent preserves context across channels, using Amazon Lex for voice, Amazon Pinpoint for mobile, and AWS AppSync for real-time synchronization. Customers can start a mortgage application on mobile and continue it with a branch representative, while Claude maintains full context and prepares documentation from data extracted by Amazon Textract.
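
The key design idea can be sketched in a few lines, assuming session state is keyed by customer and case rather than by channel. The `Session` structure, the in-memory store, and the `agent` callable (standing in for the Claude agent on Bedrock) are hypothetical.

```python
from dataclasses import dataclass, field


@dataclass
class Session:
    """Hypothetical shared state for one customer case."""
    messages: list = field(default_factory=list)
    form_data: dict = field(default_factory=dict)


def handle_turn(store, customer_id, case_id, channel, text, agent, updates=None):
    """Process one message from any channel against the shared session."""
    # The key omits the channel, so mobile, voice, and branch share one history.
    session = store.setdefault((customer_id, case_id), Session())
    session.form_data.update(updates or {})
    session.messages.append({"role": "user", "channel": channel, "text": text})

    # The agent receives every earlier turn plus all data captured so far.
    reply = agent(session.messages, session.form_data)
    session.messages.append({"role": "assistant", "channel": channel, "text": reply})
    return reply
```

In the mortgage example, income entered on mobile would already be present in `form_data` when the branch representative opens the same case.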

Escalation and human-in-the-loop design ensure smooth handoffs for complex issues. Amazon Connect monitors sentiment and complexity scores and triggers escalation workflows when needed. Claude prepares detailed summaries covering customer history, attempted resolutions, and recommendations, while Lambda functions deliver real-time expert guidance without interrupting the customer experience.
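
An escalation check of this kind might look like the following sketch. The score ranges, thresholds, and case fields are assumptions, and `recommend` is a hypothetical stand-in for the Claude call that drafts next steps.

```python
# Assumed scales: sentiment in [-1, 1], complexity in [0, 1].
SENTIMENT_FLOOR = -0.5
COMPLEXITY_CEILING = 0.8
MAX_ATTEMPTS = 2


def escalation_reasons(case):
    """List every escalation rule the case triggers (empty means none)."""
    reasons = []
    if case["sentiment"] <= SENTIMENT_FLOOR:
        reasons.append("negative_sentiment")
    if case["complexity"] >= COMPLEXITY_CEILING:
        reasons.append("high_complexity")
    if len(case["attempts"]) >= MAX_ATTEMPTS:
        reasons.append("repeated_attempts")
    return reasons


def build_handoff(case, recommend):
    """Return a summary for the human agent, or None if no escalation is needed."""
    reasons = escalation_reasons(case)
    if not reasons:
        return None
    return {
        "reasons": reasons,
        "history": case["history"],
        "attempted_resolutions": case["attempts"],
        "recommendations": recommend(case),  # Hypothetical Claude call.
    }
```

Recording the reasons alongside the summary tells the human agent why the case arrived, so the customer does not have to repeat the story.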

Portfolio optimization and advisory

Not every client gets access to your best advisors. AI agents help you deliver institutional-quality advice at scale.

Personalized investment strategies combine market analysis with individual client circumstances. Claude agents integrate client data from CRM systems, market feeds from AWS Data Exchange, and macroeconomic indicators to generate customized proposals. The system explains complex concepts in accessible language and automatically generates client-ready reports with clear reasoning, backtested performance, and risk scenarios.
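
One plausible split of responsibilities, shown in this minimal sketch, is to compute backtest figures in code and ask Claude to explain them. The fixed-weight backtest (rebalanced every period, ignoring costs and taxes), the input fields, and the prompt wording are all assumptions.

```python
import json


def backtest(weights, period_returns):
    """Total return and maximum drawdown for an assumed fixed-weight portfolio."""
    value = peak = 1.0
    max_drawdown = 0.0
    for returns in period_returns:
        # Constant weights imply rebalancing at the start of each period.
        value *= 1 + sum(w * returns[asset] for asset, w in weights.items())
        peak = max(peak, value)
        max_drawdown = max(max_drawdown, 1 - value / peak)
    return {
        "total_return": round(value - 1, 4),
        "max_drawdown": round(max_drawdown, 4),
    }


def proposal_prompt(client, weights, period_returns, macro):
    """Merge client, market, and macro inputs into a hypothetical report prompt."""
    facts = {
        "client": client,
        "allocation": weights,
        "backtest": backtest(weights, period_returns),
        "macro": macro,
    }
    return (
        "Explain this proposal in plain language. Use only the figures provided.\n"
        + json.dumps(facts, indent=2)
    )
```

Because every figure in the report comes from the computed facts, a reviewer can trace each number back to its source data.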

Risk assessment and rebalancing become continuous with 24/7 portfolio monitoring. Amazon EventBridge triggers Claude's analysis in response to market events or changes in client circumstances, and the system evaluates thousands of scenarios using Monte Carlo simulations. Claude explains its recommendations in light of tax implications, transaction costs, and client constraints (stored in Amazon RDS), while audit trails are maintained in Amazon S3.
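
To make the simulation step concrete, here is a minimal sketch that estimates value at risk (VaR) for a two-asset portfolio. VaR as the risk measure, correlated normal returns over a single period, and the client loss limit are simplifying assumptions made for illustration.

```python
import math
import random


def monte_carlo_var(weights, means, vols, rho, confidence=0.95, paths=20000, seed=7):
    """Estimate one-period VaR as a fraction of portfolio value (two assets)."""
    rng = random.Random(seed)  # A fixed seed makes the run reproducible for audit.
    losses = []
    for _ in range(paths):
        # Build two standard normal draws with correlation rho.
        z1 = rng.gauss(0, 1)
        z2 = rho * z1 + math.sqrt(1 - rho**2) * rng.gauss(0, 1)
        r1 = means[0] + vols[0] * z1
        r2 = means[1] + vols[1] * z2
        losses.append(-(weights[0] * r1 + weights[1] * r2))
    losses.sort()
    # VaR is the empirical loss quantile at the chosen confidence level.
    return losses[math.ceil(confidence * paths) - 1]


def review_portfolio(weights, means, vols, rho, loss_limit):
    """Flag the portfolio when VaR exceeds a hypothetical client loss limit."""
    var = monte_carlo_var(weights, means, vols, rho)
    return {"var_95": var, "rebalance_review": var > loss_limit}
```

An EventBridge rule could invoke `review_portfolio` after a market event and pass the result to Claude for explanation.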

Compliance and regulatory adherence are embedded directly into advisory agents. Claude agents fine-tuned on specific compliance policies are deployed through Bedrock's private endpoints. Pre-trade compliance checks validate proposed trades against mandates, restrictions, and risk limits while automatically generating required documentation, including MiFID II reports.
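
A pre-trade check could be exposed to the advisory agent as a deterministic tool, roughly as in this sketch. The `Mandate` fields and the specific rules are hypothetical examples, not the requirements of any particular regulation.

```python
from dataclasses import dataclass


@dataclass(frozen=True)
class Mandate:
    """Hypothetical client mandate."""
    restricted: frozenset
    max_position_weight: float
    max_order_value: float


def check_trade(mandate, holdings, cash, symbol, value):
    """Return violations for a trade; value > 0 buys, value < 0 sells."""
    violations = []
    # Ignoring costs, a trade moves value between cash and holdings,
    # so the portfolio total is unchanged.
    total = cash + sum(holdings.values())
    position = holdings.get(symbol, 0.0) + value

    if symbol in mandate.restricted:
        violations.append("restricted_security")
    if abs(value) > mandate.max_order_value:
        violations.append("order_size_limit")
    if value > cash:
        violations.append("insufficient_cash")
    if position < 0:
        violations.append("short_position")
    if value > 0 and position / total > mandate.max_position_weight:
        violations.append("concentration_limit")
    return violations
```

Returning every violation, rather than stopping at the first, gives the agent a complete record to cite in the compliance documentation.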

Code modernization and legacy system migration

Your COBOL systems work—they're just impossible to maintain. AI agents help you modernize gradually without risking critical operations.

Translating COBOL to modern languages goes beyond syntax conversion: the goal is to preserve business logic while modernizing the architecture. Claude agents interpret the functionality embedded in legacy code as they translate it, manage version control, and generate test suites.
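
A small, hypothetical interest calculation shows why syntax conversion alone is not enough. The COBOL fragment in the comments and its field sizes are invented for illustration; the sketch preserves its fixed-point precision, rounding rule, and size-error handling in Python.

```python
from decimal import Decimal, ROUND_DOWN, ROUND_HALF_UP

# Hypothetical COBOL source being translated:
#   01 WS-BALANCE   PIC 9(7)V99.
#   01 WS-RATE      PIC V9(4).
#   01 WS-INTEREST  PIC 9(5)V99.
#   COMPUTE WS-INTEREST ROUNDED = WS-BALANCE * WS-RATE / 12
#       ON SIZE ERROR PERFORM 900-SIZE-ERROR.

CENT = Decimal("0.01")  # V99 means two implied decimal places.
MAX_INTEREST = Decimal("99999.99")  # Largest value PIC 9(5)V99 can hold.


def monthly_interest(balance, rate, rounded=True):
    """Mirror the COMPUTE statement using decimal arithmetic."""
    # By default, ROUNDED sends ties away from zero; without it, COBOL truncates.
    mode = ROUND_HALF_UP if rounded else ROUND_DOWN
    result = (Decimal(balance) * Decimal(rate) / 12).quantize(CENT, rounding=mode)
    if result > MAX_INTEREST:
        # Counterpart of the ON SIZE ERROR branch.
        raise OverflowError("result does not fit WS-INTEREST")
    return result


print(monthly_interest("1000.00", "0.0500"))         # prints 4.17
print(monthly_interest("1000.00", "0.0500", False))  # prints 4.16
```

A one-cent difference per account adds up across a portfolio, so a generated test suite would typically compare translated outputs against results from the original program, including rounding ties and overflow cases.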

Mainframe-to-cloud transitions accelerate through comprehensive analysis of the legacy ecosystem. Claude agents work with the AWS Mainframe Modernization service to map datasets to Amazon S3, convert legacy transaction systems into containerized microservices, and transform batch jobs into workflows.
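
Mapping a dataset usually involves decoding its mainframe encoding first. This minimal sketch converts fixed-length records into JSON lines suitable for Amazon S3; the record layout, field names, and EBCDIC code page (cp037) are assumptions rather than output from any AWS tool.

```python
import json
from decimal import Decimal

# Hypothetical copybook layout, 13 bytes per record:
#   05 ACCT-ID  PIC X(8).               8 bytes of EBCDIC text
#   05 BALANCE  PIC S9(7)V99 COMP-3.    5 bytes of packed decimal
RECORD_LENGTH = 13


def unpack_comp3(raw, scale):
    """Decode packed decimal: one digit per nibble, sign in the last nibble."""
    nibbles = raw.hex()
    digits, sign = nibbles[:-1], nibbles[-1]
    if not digits.isdigit() or sign not in "abcdef":
        raise ValueError(f"invalid packed decimal: {nibbles}")
    value = Decimal(int(digits)).scaleb(-scale)
    return -value if sign in "bd" else value  # B and D mark negative values.


def dataset_to_jsonl(data):
    """Convert a fixed-length dataset into one JSON object per line."""
    if len(data) % RECORD_LENGTH:
        raise ValueError("dataset length is not a multiple of the record length")
    lines = []
    for start in range(0, len(data), RECORD_LENGTH):
        record = data[start:start + RECORD_LENGTH]
        lines.append(json.dumps({
            "acct_id": record[:8].decode("cp037").rstrip(),  # Assumed code page.
            # Stored as a string so no precision is lost to floating point.
            "balance": str(unpack_comp3(record[8:], scale=2)),
        }))
    return "\n".join(lines)
```

Text and packed fields are decoded separately because a blanket EBCDIC-to-ASCII conversion would corrupt the packed decimal bytes.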

Documentation and knowledge preservation capture decades of embedded expertise. Claude analyzes existing documentation, code comments, and runbooks and synthesizes the information into knowledge bases. Interactive sessions with experts produce technical documentation, architectural diagrams, and training materials, supporting knowledge transfer across technology generations.
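
As a sketch of the first step, a simple indexer could collect comments and call relationships from legacy code and flag undocumented areas for expert sessions. It assumes the PROCEDURE DIVISION of a fixed-format COBOL program as input; the function names and entry structure are hypothetical, and it is not a full COBOL parser.

```python
import re

# A paragraph name alone on a line, starting in Area A (columns 8 to 11).
PARAGRAPH = re.compile(r"^ {0,3}([A-Z0-9][A-Z0-9-]*)\.\s*$")
# The lookbehind keeps END-PERFORM from matching.
PERFORM = re.compile(r"(?<![A-Z0-9-])PERFORM\s+([A-Z0-9][A-Z0-9-]*)")


def index_paragraphs(source):
    """Map each paragraph to its leading comments and the paragraphs it performs."""
    entries, pending, current = {}, [], None
    for line in source.splitlines():
        indicator, code = line[6:7], line[7:72]  # Column 7, then columns 8 to 72.
        if indicator in ("*", "/"):
            pending.append(code.strip())
            continue
        code = code.upper()
        match = PARAGRAPH.match(code)
        if match:
            current = match.group(1)
            entries[current] = {"comments": pending, "calls": []}
        elif current:
            entries[current]["calls"].extend(PERFORM.findall(code))
        if code.strip():
            pending = []  # Keep only comments directly above a paragraph name.
    # Drop matches such as PERFORM UNTIL that do not name a known paragraph.
    for entry in entries.values():
        entry["calls"] = [name for name in entry["calls"] if name in entries]
    return entries


def undocumented(entries):
    """List paragraphs with no leading comments, as topics for expert sessions."""
    return [name for name, entry in entries.items() if not entry["comments"]]
```

The index could then be passed to Claude together with runbooks and design documents, and the call relationships could seed architectural diagrams.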