Chapter 07

Financial services agents in the real world

Transforming the world's largest sovereign wealth fund with AI

Challenge and solution overview

When Norwegian Bank Investment Management (NBIM), manager of Norway's $1.8 trillion sovereign wealth fund, faced the challenge of scaling operations without expanding their 700-person workforce, they turned to AI for a solution. With the fund trading around the clock across global markets and funding 20% of Norway's state budget, NBIM needed to dramatically increase efficiency while maintaining their high standards for investment analysis and decision-making.

NBIM partnered with Anthropic and AWS to deploy Claude across the entire organization as part of a comprehensive AI transformation program. The rollout combines Claude for Enterprise with custom API integrations to support work ranging from investment analysis to administrative tasks, with a target of 20% efficiency gains across all operations.

Implementation journey

NBIM built a multi-layered AI strategy centered on organizational change management and technical integration. The implementation included:

  • Claude for Enterprise, deployed to all 700 employees across laptops, phones, and tablets
  • Custom MCP (Model Context Protocol) integrations connecting Claude to internal data sources, including NBIM's Snowflake data warehouse
  • Mandatory 30-minute training modules for all staff, developed with Anthropic
  • An AI ambassador network of 20 volunteers driving adoption across departments
  • Complementary tools, including Cursor for developers and Microsoft Copilot for Office tasks
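
NBIM's integration code is not described here, but the general shape of an MCP connection to a data warehouse can be sketched. MCP messages use JSON-RPC 2.0, and a client invokes a server-side tool with a "tools/call" request. The minimal sketch below handles only that one method and omits transport, initialization, tool discovery, and authentication. An in-memory SQLite database stands in for Snowflake, and the table, its rows, and the companies_in_sector tool are all hypothetical.

```python
import json
import sqlite3

# Assumption: SQLite stands in for Snowflake; table and rows are made up.
db = sqlite3.connect(":memory:")
db.execute("CREATE TABLE holdings (company TEXT, sector TEXT)")
db.executemany(
    "INSERT INTO holdings VALUES (?, ?)",
    [
        ("Example Co A", "energy"),
        ("Example Co B", "energy"),
        ("Example Co C", "retail"),
    ],
)


def companies_in_sector(sector):
    """Hypothetical read-only tool backed by a fixed, parameterized query."""
    rows = db.execute(
        "SELECT company FROM holdings WHERE sector = ? ORDER BY company",
        (sector,),
    ).fetchall()
    return [row[0] for row in rows]


# Only tools registered here can be called.
TOOLS = {"companies_in_sector": companies_in_sector}


def handle_request(request):
    """Answer a JSON-RPC request, supporting only the tools/call method."""
    reply = {"jsonrpc": "2.0", "id": request["id"]}
    if request["method"] != "tools/call":
        reply["error"] = {"code": -32601, "message": "Method not found"}
        return reply
    params = request["params"]
    tool = TOOLS.get(params["name"])
    if tool is None:
        reply["error"] = {"code": -32602, "message": "Unknown tool"}
        return reply
    output = tool(**params.get("arguments", {}))
    # The tool output goes back to the model as a text content block.
    reply["result"] = {
        "content": [{"type": "text", "text": json.dumps(output)}],
        "isError": False,
    }
    return reply


response = handle_request({
    "jsonrpc": "2.0",
    "id": 1,
    "method": "tools/call",
    "params": {"name": "companies_in_sector", "arguments": {"sector": "energy"}},
})
print(response["result"]["content"][0]["text"])
# prints ["Example Co A", "Example Co B"]
```

In this sketch the model supplies only an argument and never writes SQL, which is one way to limit what it can read from the warehouse.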

The organization took a "learning by doing" approach, encouraging employees to create projects and share best practices. It set clear principles for data confidentiality levels and security assessments so that AI tools could be used safely with sensitive financial data. CEO engagement proved critical: leadership regularly asked employees "How have you used AI today?" to drive cultural adoption.
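
One way to combine confidentiality levels with security assessments is a simple gate: a tool may process data only if it has passed an assessment and is approved for that data's level. The sketch below illustrates the idea and is not NBIM's policy. The four level names, the tool names, and the approvals are all hypothetical.

```python
from dataclasses import dataclass
from enum import IntEnum


class Level(IntEnum):
    """Hypothetical confidentiality levels, least to most sensitive."""
    PUBLIC = 0
    INTERNAL = 1
    CONFIDENTIAL = 2
    RESTRICTED = 3


@dataclass(frozen=True)
class AITool:
    name: str
    assessed: bool    # has the tool passed its security assessment?
    max_level: Level  # most sensitive level it is approved for


def may_process(tool: AITool, data_level: Level) -> bool:
    """Allow use only for assessed tools within their approved level."""
    return tool.assessed and data_level <= tool.max_level


# Assumption: both tools and their approvals are made up for illustration.
assistant = AITool("enterprise-assistant", True, Level.CONFIDENTIAL)
pilot = AITool("unreviewed-pilot", False, Level.PUBLIC)

print(may_process(assistant, Level.INTERNAL))    # True
print(may_process(assistant, Level.RESTRICTED))  # False
print(may_process(pilot, Level.PUBLIC))          # False
```

The rule denies by default: a tool that has not been assessed is refused even for public data.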

Results and ROI

NBIM's AI transformation delivered measurable results within the first year:

  • 20% efficiency improvement achieved by June
  • 350,000+ conversations in Claude from only 700 users
  • 65,000+ projects and 172,000+ files created across the organization, from investment analysis to HR support
  • Transformed workflows that let analysts cover more companies, analyze them more often, and improve quality
  • Organization-wide adoption, with employees using Claude for everything from complex financial analysis to coding and personal productivity
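
The usage totals are easier to interpret per person. This rough calculation assumes a constant base of 700 users and treats each "+" figure as a minimum, so the results are lower bounds on the averages. They say nothing about how evenly usage was spread across employees.

```python
USERS = 700  # assumption: the user count stayed constant over the period

# Reported minimum totals (each figure is given with a "+").
totals = {"conversations": 350_000, "projects": 65_000, "files": 172_000}

# Floor division keeps each average a lower bound.
per_user = {name: count // USERS for name, count in totals.items()}

for name, average in per_user.items():
    print(f"at least {average} {name} per user on average")
# at least 500 conversations per user on average
# at least 92 projects per user on average
# at least 245 files per user on average
```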

The impact extends beyond metrics: employees report that they can focus on more strategic, enjoyable work rather than tedious tasks. As NBIM's Head of Service Provider Management noted, "I can now move on from tedious requirements writing to improving our processes, following up more on vendors, or doing greater budgeting." The cultural shift has reached the point where employees use Claude at home for personal tasks and even to help their children with schoolwork.
