Chapter 05

Architecture patterns and agentic system design

Financial institutions implementing Claude in Bedrock can choose from several proven architecture patterns, each suited to different organizational needs and levels of maturity. The patterns serve as deployment blueprints, ranging from a simple proof of concept to an enterprise-wide AI ecosystem.

Single-agent deployment model

This pattern dedicates one agent to one specific use case, which makes it a good fit for your first production deployment.

When to use this: investment research support, compliance checking, or customer inquiry handling. Start here to prove value before scaling.
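
As a rough illustration, a single compliance-checking agent can be sketched as a loop: send the question to the model, run any tool it requests, return the result, and repeat until it answers. This is a minimal sketch, assuming the request and response shapes of the Bedrock Converse API. The system prompt, the check_restricted_list tool, the placeholder ticker, and the turn limit are hypothetical.

```python
# Hypothetical prompt and data; a real deployment would query a system of record.
SYSTEM_PROMPT = "You are a compliance assistant. Check tickers before answering."
RESTRICTED_TICKERS = {"XYZ"}


def check_restricted_list(ticker):
    """Hypothetical tool: report whether a ticker is on the restricted list."""
    return {"ticker": ticker, "restricted": ticker.upper() in RESTRICTED_TICKERS}


TOOLS = {"check_restricted_list": check_restricted_list}

# Tool description in the Converse API's toolConfig format.
TOOL_CONFIG = {
    "tools": [{
        "toolSpec": {
            "name": "check_restricted_list",
            "description": "Check whether a ticker is on the restricted list.",
            "inputSchema": {"json": {
                "type": "object",
                "properties": {"ticker": {"type": "string"}},
                "required": ["ticker"],
            }},
        }
    }]
}


def run_agent(client, model_id, question, max_turns=5):
    """Call the model until it stops requesting tools, then return its text."""
    messages = [{"role": "user", "content": [{"text": question}]}]
    for _ in range(max_turns):  # Assumed cap that bounds cost and runaway loops.
        response = client.converse(
            modelId=model_id,
            system=[{"text": SYSTEM_PROMPT}],
            messages=messages,
            toolConfig=TOOL_CONFIG,
        )
        message = response["output"]["message"]
        messages.append(message)
        if response["stopReason"] != "tool_use":
            return "".join(b["text"] for b in message["content"] if "text" in b)

        # Run each requested tool and send the results back as a user turn.
        results = []
        for block in message["content"]:
            if "toolUse" in block:
                call = block["toolUse"]
                output = TOOLS[call["name"]](**call["input"])
                results.append({"toolResult": {
                    "toolUseId": call["toolUseId"],
                    "content": [{"json": output}],
                }})
        messages.append({"role": "user", "content": results})
    raise RuntimeError("Agent gave no final answer within the turn limit")
```

Here, client would typically be boto3.client("bedrock-runtime"), and model_id would be the Claude model or inference profile enabled in your account. Limiting the agent to one narrow tool keeps its behavior easier to review and audit.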

Scale up: multi-agent orchestration

In the multi-agent orchestration pattern, specialized agents collaborate on financial problems too broad for a single agent, such as comprehensive due diligence or multi-asset portfolio optimization.
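
One simple way to picture this is a fixed fan-out and fan-in: several specialists review the same due diligence task in parallel, and a lead agent merges their findings. The sketch below assumes the Bedrock Converse API request and response shapes. The specialist roles, prompts, and function names are hypothetical, and other designs (such as letting a supervisor model choose which specialists to call) are equally possible.

```python
from concurrent.futures import ThreadPoolExecutor

# Hypothetical specialist roles and prompts for a due diligence workflow.
SPECIALISTS = {
    "financial": "You review financial statements and flag material risks.",
    "legal": "You review contracts and litigation exposure.",
    "market": "You assess competitive position and market trends.",
}
LEAD_PROMPT = "You merge specialist findings into one memo and note conflicts."


def ask(client, model_id, system_prompt, text):
    """Send one message to the model under a given role and return its text."""
    response = client.converse(
        modelId=model_id,
        system=[{"text": system_prompt}],
        messages=[{"role": "user", "content": [{"text": text}]}],
    )
    blocks = response["output"]["message"]["content"]
    return "".join(b["text"] for b in blocks if "text" in b)


def run_due_diligence(client, model_id, task):
    """Fan the task out to specialists, then have the lead agent synthesize."""
    with ThreadPoolExecutor(max_workers=len(SPECIALISTS)) as pool:
        futures = {
            name: pool.submit(ask, client, model_id, prompt, task)
            for name, prompt in SPECIALISTS.items()
        }
        # result() re-raises a specialist's exception instead of hiding it.
        findings = {name: future.result() for name, future in futures.items()}

    # Label each finding so the lead agent can attribute claims to a source.
    briefing = "\n\n".join(f"[{name}]\n{text}" for name, text in findings.items())
    memo = ask(client, model_id, LEAD_PROMPT, f"Task: {task}\n\n{briefing}")
    return {"findings": findings, "memo": memo}
```

Returning the individual findings alongside the memo lets a human reviewer trace a conclusion back to the specialist that produced it. In practice, each specialist would likely have its own tools and data permissions.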

Architecture components

These reference architectures give financial institutions a blueprint for deploying Claude-powered AI agents that are secure, scalable, and integrated with their existing technology, whether they start with a focused single-agent deployment or scale to a multi-agent ecosystem.

Access full implementation details for Claude in Bedrock here.