Chapter 01

Executive summary

Your team is stuck between two worlds.

Financial institutions face mounting pressure on three fronts: aging infrastructure that requires costly modernization, digital-native competitors that are capturing market share, and customers who expect real-time, personalized financial experiences. Manual tools and processes, once hallmarks of prudent risk management, now create operational bottlenecks that limit growth and innovation.

Here's the good news: teams using AI agents are already turning these pain points into competitive advantages. Financial services leaders like Verisk and Norges Bank Investment Management (NBIM) are helping millions of customers at once, catching fraud before it happens, and compressing weeks-long loan processes into same-day approvals.

In this guide, we'll demonstrate how to build secure, scalable AI agents using Claude, Anthropic's family of state-of-the-art foundation models designed for safety and reliability, deployed through Amazon Bedrock's fully managed generative AI infrastructure.

What you'll learn

  • How financial services organizations use autonomous AI agents for fraud detection, customer service, and more
  • Step-by-step blueprints for building agents with Claude in Amazon Bedrock that work within your existing systems
  • Realistic timelines and team structures based on what actually works
  • Stories from Verisk and NBIM showing real results, not just promises

Ready to move beyond AI experiments to production-scale deployments that meet the compliance, security, and performance standards your financial institution requires?

Let's dive in.