Chapter 08
Getting started
Throughout this guide, we've shown how teams like yours use AI agents to solve real problems: automating painful workflows, delighting customers, and staying ahead of compliance requirements. Claude's intelligence combined with AWS's infrastructure gives you everything you need to join them.
The future belongs to teams that start building today.
Ready to move from endless planning to agents that ship?
Contact Anthropic at sales@anthropic.com or reach out to AWS Financial Services.
Learn more: https://claude.com/solutions/financial-services (opens in new tab)
Resources to get started
- Anthropic Documentation: Complete guides at docs.anthropic.com
- Anthropic Academy: Level up your team at academy.anthropic.com
- Building effective agents: Engineering best practices at anthropic.com/research/building-effective-agents
- AWS Financial Services: Latest innovations at aws.amazon.com/blogs/industries/category/industries/financial-services/
- Amazon Bedrock: Deployment guides at docs.aws.amazon.com/bedrock/