Building your implementation roadmap, timelines, and team
Chapter 06
Implementing autonomous AI agents in financial services requires careful planning that addresses regulatory requirements, risk management, and operational resilience. This chapter outlines a structured approach for deploying Claude-powered agents on AWS within financial institutions.
Implementation roadmap
Phase 1: Prove value with a pilot
- Pick your battle carefully: Choose a painful but contained problem. Equity research support or tier-1 customer inquiries work well. Avoid anything touching core trading systems initially.
- Build your coalition: Partner with 2-3 senior users who'll champion the project. Their feedback and credibility matter more than perfect technology.
- Define clear success metrics: Set measurable, achievable targets, such as 85% accuracy on defined tasks, 50% time savings, and positive user feedback.
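
Success metrics are easier to defend when the pass/fail rule is written down before the pilot starts. Here is a minimal sketch that scores a pilot against the example targets of 85% accuracy and 50% time savings. The `TaskResult` record, the `evaluate_pilot` helper, the sample values, and the reading of "positive user feedback" as an average of 4 or more on a 1-5 survey are all assumptions for illustration.

```python
from dataclasses import dataclass

MIN_ACCURACY = 0.85      # example target from the pilot criteria
MIN_TIME_SAVINGS = 0.50  # example target from the pilot criteria
MIN_FEEDBACK = 4.0       # assumption: "positive" = average of 4+ on a 1-5 survey


@dataclass(frozen=True)
class TaskResult:
    """Hypothetical record of one pilot task reviewed by a senior user."""
    correct: bool
    baseline_minutes: float  # time the task takes without the agent
    agent_minutes: float     # time the task takes with the agent
    feedback: int            # 1-5 survey score


def evaluate_pilot(results: list[TaskResult]) -> dict[str, bool]:
    """Hypothetical helper: report whether each success metric was met."""
    if not results:
        raise ValueError("no pilot results to evaluate")
    n = len(results)
    accuracy = sum(r.correct for r in results) / n
    # Compare total minutes, so long tasks weigh more than short ones.
    baseline = sum(r.baseline_minutes for r in results)
    time_savings = 1 - sum(r.agent_minutes for r in results) / baseline
    feedback = sum(r.feedback for r in results) / n
    return {
        "accuracy": accuracy >= MIN_ACCURACY,
        "time_savings": time_savings >= MIN_TIME_SAVINGS,
        "feedback": feedback >= MIN_FEEDBACK,
    }


# Made-up sample: nine good tasks and one miss that saved no time.
sample = [TaskResult(True, 60, 24, 4)] * 9 + [TaskResult(False, 60, 60, 2)]
print(evaluate_pilot(sample))
# {'accuracy': True, 'time_savings': True, 'feedback': False}
```

Reporting each metric separately, rather than as one blended score, shows sponsors exactly which target the pilot missed.
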
Phase 2: Expand strategically
- Connect to more systems: Add market data feeds, CRM systems, and risk databases. Each integration widens the range of tasks your agent can handle.
- Coordinate agents: Progress from single agents to teams. Let research agents feed portfolio construction agents. Start with simple workflows before attempting complex orchestration.
- Build your AI team: Combine technologists with business experts. The best agents come from teams that deeply understand both domains.
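
The simplest form of agent coordination is a sequential handoff, where one agent's structured output is checked and then passed to the next. Here is a minimal sketch of a research agent feeding a portfolio construction agent. Both agents are stubs standing in for model-backed calls, and the `ResearchNote` schema, tickers, conviction scores, and proportional weighting rule are hypothetical.

```python
from dataclasses import dataclass


@dataclass(frozen=True)
class ResearchNote:
    """Hypothetical handoff schema between the two agents."""
    ticker: str
    conviction: float  # assumed to fall between 0.0 and 1.0


def research_agent(tickers: list[str]) -> list[ResearchNote]:
    """Stub: returns made-up scores where a real agent would call a model."""
    canned = {"AAA": 0.75, "BBB": 0.5}
    return [ResearchNote(t, canned.get(t, 0.0)) for t in tickers]


def validate(notes: list[ResearchNote]) -> list[ResearchNote]:
    """Reject out-of-range scores before they reach the next agent."""
    for note in notes:
        if not 0.0 <= note.conviction <= 1.0:
            raise ValueError(f"conviction out of range for {note.ticker}")
    return notes


def portfolio_agent(notes: list[ResearchNote]) -> dict[str, float]:
    """Stub: assumes weights proportional to conviction, skipping zero scores."""
    kept = [n for n in notes if n.conviction > 0]
    total = sum(n.conviction for n in kept)
    return {n.ticker: n.conviction / total for n in kept}


def run_workflow(tickers: list[str]) -> dict[str, float]:
    """Sequential handoff: research, then validation, then construction."""
    return portfolio_agent(validate(research_agent(tickers)))


print(run_workflow(["AAA", "BBB", "CCC"]))
# {'AAA': 0.6, 'BBB': 0.4}
```

A typed schema with a validation step between agents gives technologists and business experts one concrete place to agree on what a valid handoff looks like.
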
Phase 3: Scale across the enterprise
- Deploy agent networks: Enable complex workflows like automated compliance checks and continuous portfolio rebalancing.
- Implement proper governance: Align with model risk management guidance such as SR 11-7. Document how each agent is built, validated, and monitored. Make decisions auditable.
- Measure real impact: Track operational errors, response times, and compliance scores. Show concrete ROI to secure continued investment.
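
One way to make agent decisions auditable is a hash-chained log, where each entry includes the hash of the one before it so that later edits become detectable. Here is a minimal sketch of that technique. The field names, helper functions, agent name, and sample records are assumptions, and the sketch covers tamper evidence only, not the full scope of SR 11-7.

```python
import copy
import hashlib
import json
from datetime import datetime, timezone

GENESIS = "0" * 64  # placeholder "previous hash" for the first entry


def digest(entry: dict) -> str:
    """SHA-256 over every field except the stored hash itself."""
    body = {k: v for k, v in entry.items() if k != "hash"}
    return hashlib.sha256(json.dumps(body, sort_keys=True).encode()).hexdigest()


def record_decision(log: list, agent: str, model_version: str,
                    inputs: dict, decision: str) -> None:
    """Hypothetical helper: append one decision, linked to the prior entry."""
    entry = {
        "timestamp": datetime.now(timezone.utc).isoformat(),
        "agent": agent,
        "model_version": model_version,
        "inputs": copy.deepcopy(inputs),  # snapshot, so callers cannot mutate it
        "decision": decision,
        "prev_hash": log[-1]["hash"] if log else GENESIS,
    }
    entry["hash"] = digest(entry)
    log.append(entry)


def verify(log: list) -> bool:
    """Return False if an entry was edited or a link in the chain is broken."""
    prev = GENESIS
    for entry in log:
        if entry["prev_hash"] != prev or entry["hash"] != digest(entry):
            return False
        prev = entry["hash"]
    return True


# Made-up records for illustration.
audit_log: list = []
record_decision(audit_log, "compliance-check", "v1", {"order": 1}, "approve")
record_decision(audit_log, "compliance-check", "v1", {"order": 2}, "escalate")
print(verify(audit_log))  # True
```

A chain like this cannot detect a truncated tail or a full rewrite on its own, so it would likely be paired with write-once storage or an externally held copy of the latest hash.
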
Realistic timelines for your planning
In financial services, realistic implementation timelines are critical for success. Unlike teams in other industries that can deploy and iterate quickly, financial institutions must navigate regulatory approvals, risk assessments, and stakeholder alignment at each stage. Setting appropriate expectations upfront helps secure executive buy-in, allocate sufficient resources, and avoid the perception of failure when deployments take longer than anticipated.
To scope effectively, start by placing your use case in one of these risk tiers:
- Low-risk internal agent: 4-5 months (research assistant, back-office automation)
- Medium-risk customer-facing: 6-9 months (service chatbot, account opening)
- High-risk trading/advisory: 9-12 months (portfolio management, trade execution)
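
These ranges can be turned into a launch window for executive planning. Here is a minimal sketch using the month ranges from the list. The two yes/no screening questions, the rule that trading or advisory activity takes precedence, the helper names, and the start date are assumptions; your risk function would own the real classification.

```python
import calendar
from datetime import date

# (minimum, maximum) months, taken from the list of risk categories.
TIMELINE_MONTHS = {"low": (4, 5), "medium": (6, 9), "high": (9, 12)}


def classify(customer_facing: bool, trading_or_advisory: bool) -> str:
    """Hypothetical rule: the riskiest attribute decides the category."""
    if trading_or_advisory:
        return "high"
    return "medium" if customer_facing else "low"


def add_months(start: date, months: int) -> date:
    """Shift by calendar months, clamping to the last day of short months."""
    index = start.month - 1 + months
    year, month = start.year + index // 12, index % 12 + 1
    day = min(start.day, calendar.monthrange(year, month)[1])
    return date(year, month, day)


def launch_window(start: date, tier: str) -> tuple[date, date]:
    """Earliest and latest expected launch dates for a category."""
    low, high = TIMELINE_MONTHS[tier]
    return add_months(start, low), add_months(start, high)


# Example: a service chatbot with an assumed kickoff date.
tier = classify(customer_facing=True, trading_or_advisory=False)
earliest, latest = launch_window(date(2026, 1, 15), tier)
print(tier, earliest, latest)  # medium 2026-07-15 2026-10-15
```
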
Use the following template to break your timeline into phases and milestones:
Implementation timeline template
| Phase | Key Milestones | Expected Outcomes |
|---|---|---|
| Technical Foundation | Bedrock setup in production VPC security controls per FFIEC guidelines; Claude model access and testing; MCP server deployment for 1-2 data sources | Secure infrastructure meeting compliance requirements |
| Pilot Development | Use case documentation and approval; Agent development with domain experts; Testing with business users; Model validation documentation | Validated agent with documented performance metrics |
| Production Readiness | Information security review; Model risk assessment (SR 11-7); Business continuity planning; Controlled production release | Approved agent in production with monitoring |
| Scaling and Optimization | Additional use case deployment; Cross-functional agent coordination; Performance tuning; Compliance reporting integration | Multiple agents supporting business processes |
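
The template can also serve as a set of stage gates, so a project advances only when every milestone in the current phase is signed off. Here is a minimal sketch with shortened milestone names from the table. Treating the phases as strictly sequential is an assumption, and `current_gate` is a hypothetical helper.

```python
from typing import Optional

# Phases in table order; milestone names are shortened from the template.
PHASES = {
    "Technical Foundation": [
        "Bedrock setup", "Security controls",
        "Claude model access", "MCP server deployment",
    ],
    "Pilot Development": [
        "Use case approval", "Agent development",
        "Business user testing", "Model validation documentation",
    ],
    "Production Readiness": [
        "Information security review", "Model risk assessment",
        "Business continuity planning", "Controlled production release",
    ],
    "Scaling and Optimization": [
        "Additional use cases", "Cross-functional coordination",
        "Performance tuning", "Compliance reporting integration",
    ],
}


def current_gate(signed_off: set[str]) -> Optional[tuple[str, list[str]]]:
    """Hypothetical helper: return the first phase with open milestones.

    Assumes phases run strictly in order. Returns None when all are done.
    """
    for phase, milestones in PHASES.items():
        open_items = [m for m in milestones if m not in signed_off]
        if open_items:
            return phase, open_items
    return None


# Pilot work has started, but one foundation milestone is still open.
done = {"Bedrock setup", "Claude model access",
        "MCP server deployment", "Agent development"}
print(current_gate(done))  # ('Technical Foundation', ['Security controls'])
```

Work finished early in a later phase does not move the gate, which keeps an open control from being hidden by progress elsewhere.
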
Building your team
The timelines above demand specialized teams that can operate effectively within financial services constraints. AI expertise alone is not enough; you need professionals who can translate that expertise into compliant, production-ready systems that meet institutional standards.
Resourcing suggestions
| Role | FTE Allocation | Key Responsibilities | Required Experience |
|---|---|---|---|
| Core Technical Team | | | |
| AI/ML Engineer | 1-2 | Agent development, prompt optimization, testing | LLM experience, Python, some financial markets knowledge |
| Cloud Engineer | 1 | AWS infrastructure, security implementation | AWS certified, financial services cloud experience |
| Integration Developer | 1-2 | System connectors, API development | Capital markets systems, FIX protocol, REST APIs |
| Platform Engineer | 1 | Deployment automation, monitoring setup | DevSecOps, financial services compliance |
| Business Stakeholders | | | |
| Business Analyst | 1-2 | Requirements gathering | Front/middle office experience, process documentation |
| Product Owner | 1 | Stakeholder management, prioritization, user testing coordination | Trading/banking operations, agile delivery |
| Training Lead | 0.5-1 | User adoption, documentation | Financial services training, change management |
| Risk and Compliance | | | |
| Model Risk Manager | 0.25 | Model validation, ongoing monitoring | SR 11-7 expertise, quantitative background |
| Compliance Analyst | 0.25 | Regulatory review, policy updates | FINRA/SEC regulations, AI governance |
| Information Security | 0.25 | Security assessments, access reviews | Financial services security, cloud security |
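
For budgeting, the allocations can be rolled up into a total headcount and combined with a project duration. Here is a minimal sketch using the FTE ranges from the table and the 4-5 month range for a low-risk internal agent. It assumes every role stays at its listed allocation for the whole project, which is a simplification, and the helper names are hypothetical.

```python
# (minimum, maximum) FTE per role, copied from the resourcing table.
TEAM = {
    "Core Technical Team": {
        "AI/ML Engineer": (1, 2),
        "Cloud Engineer": (1, 1),
        "Integration Developer": (1, 2),
        "Platform Engineer": (1, 1),
    },
    "Business Stakeholders": {
        "Business Analyst": (1, 2),
        "Product Owner": (1, 1),
        "Training Lead": (0.5, 1),
    },
    "Risk and Compliance": {
        "Model Risk Manager": (0.25, 0.25),
        "Compliance Analyst": (0.25, 0.25),
        "Information Security": (0.25, 0.25),
    },
}


def total_fte() -> tuple[float, float]:
    """Hypothetical helper: sum the low and high ends across all roles."""
    ranges = [r for group in TEAM.values() for r in group.values()]
    return sum(lo for lo, _ in ranges), sum(hi for _, hi in ranges)


def person_months(min_months: int, max_months: int) -> tuple[float, float]:
    """Assumes constant staffing: pairs low with low and high with high."""
    lo, hi = total_fte()
    return lo * min_months, hi * max_months


print(total_fte())          # (7.25, 10.75)
print(person_months(4, 5))  # (29.0, 53.75)
```

In practice, roles such as the Training Lead may ramp up in later phases, so a phase-by-phase staffing plan would refine this range.
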