Chapter 02

Why financial services institutions need AI agents (now)

Most financial services teams are drowning in manual work while trying to meet rising customer expectations, and existing solutions fall short. The gap between what you need to deliver and what your current tools allow keeps growing, and it costs more than money: it wears down your staff, drives away customers, and strains your compliance teams.

The cost of the status quo

Manual approaches to financial services operations carry hidden costs that compound annually:

Your people are buried in repetitive tasks

Think about your last commercial loan application. How many systems did it touch? How many people had to move data between them by hand? Each handoff adds hours, introduces errors, and frustrates both your team and your customers. Multiply that across thousands of transactions and you're looking at millions in preventable costs, plus burned-out employees who could be doing more valuable work.
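
To see how small handoffs can add up to millions, here is a rough back-of-the-envelope sketch. It assumes each handoff takes a fixed amount of staff time and that some fraction of handoffs cause errors that need rework. The function name, its parameters, and every number below are hypothetical placeholders, not benchmarks, so swap in your own figures.

```python
def annual_handoff_cost(
    transactions: int,
    handoffs_per_transaction: int,
    hours_per_handoff: float,
    error_rate: float,
    rework_hours_per_error: float,
    hourly_cost: float,
) -> float:
    """Hypothetical helper: estimate yearly labor cost of manual handoffs."""
    handoffs = transactions * handoffs_per_transaction
    # Time spent moving data between systems.
    handling_hours = handoffs * hours_per_handoff
    # Assumption: each handoff has the same chance of causing an error.
    rework_hours = handoffs * error_rate * rework_hours_per_error
    return (handling_hours + rework_hours) * hourly_cost


# All inputs are illustrative assumptions, not measured data.
cost = annual_handoff_cost(
    transactions=5_000,
    handoffs_per_transaction=6,
    hours_per_handoff=1.5,
    error_rate=0.02,
    rework_hours_per_error=4,
    hourly_cost=50,
)
print(f"${cost:,.0f}")  # prints $2,370,000
```

In this simple model, cost scales directly with the number of handoffs: cutting six handoffs to three halves the total. It counts labor only, leaving out delays, lost customers, and turnover.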

Customers leave for better experiences

Your customers can split a dinner bill instantly on their phones, yet opening a new account with you takes days. They're not being unreasonable; they're comparing you to every other digital experience they have. Each friction point pushes them toward competitors who've figured out how to make finance feel effortless. And with customer acquisition costs through the roof, losing loyal customers to clunky processes hits twice as hard: you lose their business, then pay again to replace them.

Compliance keeps getting more complex (and expensive)

Regulatory requirements grow more intricate every year, and manual compliance processes can't keep up. Fines are only the direct cost. Your compliance teams also spend most of their time on repetitive checks instead of catching sophisticated threats. As regulations evolve, throwing more people at the problem becomes unsustainable.

How autonomous AI agents change the game

Instead of patching each problem with a point solution, leading teams are deploying AI agents that tackle these interconnected challenges (manual work, customer friction, and compliance load) while working within existing constraints.

The key? Start small. Pick one specific pain point, prove the value, then expand. The teams seeing real results aren't trying to transform everything overnight. They're building confidence with targeted wins.